Projects can now message each other
You can now let one project message your other projects, in beta on Pro, Max, and Ultra plans.

New features and improvements across Claude.

Project tags are now generally available for eligible Claude Enterprise organizations. You can tag projects, chats, and sessions with codes your organization already uses and see most of their spend by tag.
You can now move your own chats into your private projects, in beta on Pro, Max, and Ultra plans.
The new version of Projects, where Claude runs related work as parallel threads, is now in beta on Team and Enterprise plans.

In beta, you can share a link to a thread from a personal project, and signed-in viewers can read the thread.
In beta, you can tag projects with your charge codes or client-matter numbers and see most project spend grouped by tag.
Describe what needs to get done, and Claude manages the work: it scopes the task, runs parallel threads, then reviews and assembles the results.
Claude Enterprise organizations can now share skills with a whole group. An admin must first turn on group sharing for skills and allow sharing with that group.