Claude for Google Workspace™ (beta)

Expertise in every app

Put Claude to work in Google Docs, Sheets, and Slides, or work on your files directly in Claude. Draft, analyze, and build in the file you have open. Accept or edit any change.

Claude for Google Docs

Draft from scratch, tighten wording and structure, and review each change as a suggestion you can apply or dismiss.

Claude for Google Sheets

Build financial models, analyze your data, and pull in live numbers from your data sources.

Claude for Google Slides

Build slides from your deck's layouts, edit what you've selected, and flag overlapping elements.

Review suggested edits

See suggested edits in Docs, highlighted cells in Sheets, and new slides before you accept them. You stay in control of what changes.

Keep your formatting

Claude builds from your deck's theme, follows your heading styles, and leaves surrounding formatting intact.

Admin controls, built in

Claude sees your open file and any connectors you turn on. With Google’s Sheets permission, it can also read, change, and delete any spreadsheet you can open. Workspace admins control who can install the add-on.

Bring in your tools

Use connectors to pull context from your other tools into the sidebar.

Turn workflows into skills

When a process works, save it as a skill. Your team can then run it the same way in Docs, Sheets, and Slides.

Set your preferences

Tell Claude how you build a model or draft a memo. It follows the same approach next time.

Bring in reference files

Drop a PDF, CSV, or Office file into the sidebar. Claude reads it alongside your open file.

Claude for Google Workspace is an add-on that brings Claude into Google Docs, Google Sheets, and Google Slides. You can also work on your files directly in Claude.

If your organization uses both Google Workspace and Microsoft 365, the sidebar will feel familiar in each. Claude for Google Workspace covers Docs, Sheets, and Slides, and Claude for Microsoft 365 covers Excel, PowerPoint, Word, and Outlook. Teams can use Claude in whichever suite they work in.

You can install Claude from the Google Workspace Marketplace, or your Google Workspace admin can deploy it to your domain or selected groups from the Google Admin console. Once it’s installed, open a file and choose Extensions, then Claude, then Open Claude.

Claude can read the file you open it in, including any text, cells, or slides you’ve selected, plus content from connectors your organization has enabled. Its access matches your existing Google sharing permissions, so it reaches only what you can already access. With Google’s Sheets permission, it can also read, change, and delete any spreadsheet you can open.

For consumer plans, your data is handled according to our Privacy Policy.

For Team and Enterprise plans, your data is handled according to our Commercial Terms and Data Processing Addendum (DPA).

To learn more, see “Use Claude for Google Workspace” in the Help Center, or contact your Anthropic account team.

Google Workspace, Google Docs, Google Sheets, and Google Slides are trademarks of Google LLC.