Claude for Microsoft 365

Work without the window shuffle

Claude works inside Excel, PowerPoint, Word, and Outlook. Start in your inbox, end in the deck. It remembers everything in between.

Claude for Excel

Ask about any cell, update assumptions without breaking formulas, and build models from scratch.

Claude for PowerPoint

Build slides in your template, edit what you've selected, and generate native charts and diagrams.

Claude for Word

Edit with tracked changes, respond to comment threads, and update content using company styles.

Claude for Outlook

Triage your inbox in one prompt, draft replies that wait for you to send, and find time across calendars.

Turn an email into a deliverable

Triage your email, open the brief in Word, build the model in Excel, make the deck in PowerPoint, and draft the review invite. Context carries across each step.

Clear your inbox before the meeting

Ask Claude what needs your attention, get replies drafted for a few quick wins, and open the brief from your inbox. The context follows the brief into Word.

Build a model from a brief

Ask Claude to build the model behind your Word brief. It opens Excel, pulls the numbers from the doc, and builds real formulas across multiple tabs.

Draft in your template

Point Claude at a brief, a dataset, or a thread. It drafts sections in your heading styles, populates tables in place, and keeps your numbering intact.

Every edit is reviewable

Tracked changes in Word, highlighted cells in Excel, drafts that wait in Outlook. Nothing goes out or gets saved until you say so.

Your templates and formatting

Claude follows your rules for slide masters, heading styles, formula structures, and numbering, so you stay on brand.

Enterprise security, built in

Sign in with a Claude account, or connect through your cloud provider. Claude works within your existing compliance framework.

One conversation across all your apps

Context carries from Outlook to Word to Excel to PowerPoint. Change one thing, and every open file catches up.

Deploy through your preferred cloud

Connect with your Microsoft Foundry, Amazon Bedrock, or Gemini Enterprise Agent Platform credentials.

Bring any document into the conversation

Drop a PDF or doc into any sidebar. Claude reads it alongside your open file and can reference it in the other apps.

Turn workflows into Skills

Once a process works the way you want, save it as a Skill. Your team can use it the same way in all four apps.

Type or talk, whichever is faster

Use dictation to talk to Claude in a sidebar instead of typing.

Access connectors

Pull in context from outside sources without leaving the sidebar.

Claude for Excel, PowerPoint, Word, and Outlook are generally available on all paid Claude plans.

Claude for Microsoft 365 is available on Amazon Bedrock, Gemini Enterprise Agent Platform, and Microsoft Foundry.

Claude inherits your heading styles, slide masters, formula conventions, and numbering. Edit one section without disturbing the rest.

Nothing is sent without you. Drafts and calendar invites open in Outlook's native compose form and wait for you to click Send.