Claude in Chrome
A helping hand across all your tabs
Claude in Chrome reads the page you’re signed in to, then clicks, types, and fills forms while you decide what happens next.
Available on all paid plans.
No more copying, pasting, and switching tabs.
From browser research to finished deliverables
Pair Claude in Chrome with Claude Cowork to turn web research into polished content. Claude in Chrome navigates and gathers information, and Claude Cowork produces Excel models, comparison decks, and reports, so you never have to copy and paste.
Works with Claude Code
Connect your development workflow to Chrome and get a partner that tests and iterates with you.
Uses your everyday tools
Bring Claude into the apps you already use and get more out of them, without leaving the browser.
Runs tasks in the background
Start a workflow and move on. Claude completes tasks while you focus elsewhere.
Pull metrics from analytics dashboards
Claude can navigate your analytics dashboard, extract the numbers you need, and compile them into a summary. No exports, no tab-switching, no manual copying.
Organize files in Google Drive
Claude can sort through your Drive, create a folder structure, move files where they belong, and flag duplicates and old files for you to review. You approve the changes instead of doing the sorting yourself.
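
To make the "flag, then review" step concrete, here is a minimal sketch of one way duplicates and old files could be identified. It is an illustration, not how Claude does it. The DriveFile record, the checksum comparison, the flag_for_review name, and the one-year cutoff are all assumptions.

```python
from collections import defaultdict
from dataclasses import dataclass
from datetime import date, timedelta


@dataclass(frozen=True)
class DriveFile:
    """Hypothetical file record; not a Google Drive API type."""
    name: str
    checksum: str  # assumption: identical content yields an identical checksum
    modified: date


def flag_for_review(files, today, max_age_days=365):
    """Hypothetical helper: report candidates without moving or deleting anything."""
    # Group file names by content checksum; groups of two or more are duplicates.
    by_checksum = defaultdict(list)
    for f in files:
        by_checksum[f.checksum].append(f.name)
    duplicates = [names for names in by_checksum.values() if len(names) > 1]

    # Assumption: "old" means not modified within max_age_days.
    cutoff = today - timedelta(days=max_age_days)
    old = [f.name for f in files if f.modified < cutoff]

    return {"duplicates": duplicates, "old": old}
```

The function only returns a report, so every change still waits for your approval.
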
Prepare and plan from your calendar
Claude can read your calendar, pull context from email threads, flag which meetings you need to prepare for, and book rooms for meetings that don’t have one. Run it every evening and start each day knowing what’s coming.
Research competitors, get a comparison deck
Claude in Chrome visits competitor sites and pulls pricing, features, and positioning. Claude Cowork compiles everything into a formatted PowerPoint ready for your next strategy meeting.
Log sales calls to your CRM
Claude can read your calendar, match attendees to Salesforce contacts, and draft activity logs for each call. You add notes and approve before anything gets created.
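
The match-and-draft step can be pictured with a small sketch, assuming attendees are matched to contacts by email address. The dictionary fields and the draft_call_logs name are hypothetical; they are not Salesforce objects or Claude’s actual logic.

```python
def draft_call_logs(events, contacts):
    """Hypothetical helper: build unapproved log drafts from calendar events."""
    # Assumption: email address, compared case-insensitively, is the match key.
    by_email = {c["email"].lower(): c["name"] for c in contacts}

    drafts = []
    for event in events:
        matched, unmatched = [], []
        for email in event["attendees"]:
            name = by_email.get(email.lower())
            if name is None:
                unmatched.append(email)  # kept so a person can resolve it
            else:
                matched.append(name)

        # Assumption: events with no known contact are not sales calls.
        if matched:
            drafts.append({
                "subject": event["title"],
                "contacts": matched,
                "unmatched": unmatched,
                "notes": "",        # you fill this in
                "approved": False,  # nothing is created until you approve
            })
    return drafts
```
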
Clean up promotional emails
Claude can scan your inbox for marketing emails, newsletters, and automated notifications, then list them for you to review before deleting in bulk.
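
As a rough illustration of what separates these messages from personal mail, the sketch below uses a simple header heuristic on raw messages. This is a swapped-in technique, not Claude’s method, and the looks_bulk and review_list names are hypothetical.

```python
from email import message_from_string


def looks_bulk(raw):
    """Hypothetical heuristic: True if headers suggest list or automated mail."""
    msg = message_from_string(raw)
    # Newsletters and marketing mail commonly carry List-Unsubscribe.
    if msg["List-Unsubscribe"] is not None:
        return True
    # Some senders mark mass mail with a Precedence header.
    if (msg["Precedence"] or "").strip().lower() in {"bulk", "list"}:
        return True
    # Any Auto-Submitted value other than "no" signals an automated message.
    return (msg["Auto-Submitted"] or "no").strip().lower() != "no"


def review_list(raw_messages):
    """Return subjects of candidate messages; nothing is deleted here."""
    return [message_from_string(m)["Subject"] for m in raw_messages if looks_bulk(m)]
```

Receipts and security alerts can match these signals too, so review the list before any deletion.
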

Reach the web that has no API
Access internal tools, legacy portals, admin consoles, and invoice systems. Claude works with the logins you have, on the tab in front of you. Drag more tabs into Claude’s tab group and Claude works across all of them.

Your whole setup, in the side panel
The side panel now runs a full Claude Cowork session. The skills, plugins, and connectors you’ve already built are there, with nothing to set up in the browser.

Your session follows you
Every conversation saves to your history. Sessions live with your account, not the machine, so you can start in Chrome and continue on desktop or mobile without re-explaining the task. A skill you save in the side panel runs from any surface too.

Three ways to access the extension
Use the side panel when the work is on the page in front of you and nothing else needs to be open. Use Claude Cowork when the browser is one step in a longer job. Use Claude Code when you’re building the site you’re testing.

Hidden instructions on a page can try to redirect Claude’s actions. Claude in Chrome has built-in defenses that have been tested against real attacks, but we still recommend the habits below.
What we built
Automatically approve actions with guardrails
If you choose, Claude can work through a task without asking you to approve each step. Before it acts on a page, a separate safety check reviews the action for risk and for instructions hidden by the site, and alerts you if anything seems off.
Give permissions, site by site
If you prefer more control, switch to Permissions Mode. You grant access one site at a time.
Claude stops before taking sensitive actions
Purchases, financial actions, and other irreversible steps wait for your approval.
Admins decide for the organization
On Team and Enterprise plans, admins turn the extension on or off org-wide and set site allowlists and blocklists.
What we recommend
Don’t use it for sensitive workflows
Skip banking, health records, and anything involving credentials you wouldn’t share. Start with workflows you already know well.
Review Claude’s prompts
Claude asks before financial, personal, or work-critical actions. Review its prompts carefully.
Watch for unusual behavior
Some sites hide instructions that try to override yours. Our classifiers provide a defense, but if Claude acts unexpectedly, pause and review.
Tell us when something looks wrong
Report issues through the feedback options. It’s how we catch attacks we haven’t seen.
Claude Cowork now includes its own built-in browser, with nothing to install and fully separate from your own browsing. If you’re new to browser use, Claude uses the built-in browser by default. If you already use Claude in Chrome, that stays your default and Claude keeps working in your browser, where you’re already signed in. Switch anytime in Settings → Cowork → Preferred browser.
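
The default-browser rule reduces to a short decision. This sketch restates it under the assumption that an explicit Preferred browser setting takes priority; the function name, parameters, and return values are hypothetical.

```python
def active_browser(already_uses_chrome_extension, preferred=None):
    """Hypothetical helper: pick "built-in" or "chrome" for a Cowork session."""
    # Assumption: a choice made in Settings overrides the default.
    if preferred is not None:
        return preferred
    # Existing Claude in Chrome users keep Chrome; new users get the built-in browser.
    return "chrome" if already_uses_chrome_extension else "built-in"
```
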
Avoid financial transactions, password management, and anything involving sensitive personal data. Start with trusted sites and familiar workflows where you’re comfortable having Claude take actions. Make sure your use complies with our acceptable use policy.
Browser AI faces unique security risks. In a prompt injection attack, for example, a malicious actor tries to trick Claude into unintended actions such as sharing your bank information or deleting important files. While we’ve implemented protections, they aren’t foolproof. Attack vectors are constantly evolving, and Claude may hallucinate, leading to actions that you did not intend. We’ve shared our testing results in a blog post, including possible attack scenarios, so you can make informed decisions. We strongly encourage you to read about the risks before using this product.
On its own, Claude in Chrome helps you navigate, extract information, and take actions in your browser. Paired with Claude Cowork, Chrome becomes the research layer for larger tasks. Claude gathers information from the web, then Claude Cowork produces finished files like Excel workbooks, PowerPoint decks, and formatted reports. Both Claude in Chrome and the built-in browser remain available in Cowork. Claude uses the built-in browser by default unless you already use Claude in Chrome; you can pick your default in Settings → Cowork → Preferred browser.
This is a Google Chrome extension. The use of information received from Google APIs will adhere to the Chrome Web Store User Data Policy, including the Limited Use requirements.