Join us for a day of hands-on workshops, live demos of new capabilities, and conversations with the teams behind Claude. Watch live from anywhere, or apply for an in-person seat in San Francisco, London, or Tokyo.

San Francisco May 06
London May 19
Tokyo June 10

In-person applications are now closed. Applicants will be notified of their status in early April.

Demand for Code with Claude outpaced the room, so we extended.

Extended is a second event just for independent developers and early-stage founders, with founder stories, builder deep-dives, and laptops-open workshops from our Applied AI team. Code with Claude is where you hear what's new. Extended is where you see it in the wild.

San Francisco May 07
London May 20
Tokyo June 11

Code with Claude is a series of developer events hosted by Anthropic.

Code with Claude is designed for software developers, engineers, and technical leaders who are building with AI. Whether you're just getting started with Claude or are an experienced builder, you'll find sessions tailored to your level.

In-person space is limited. Applications are now closed, and accepted attendees will be notified via email in early April.

The San Francisco (May 6), London (May 19), and Tokyo (June 10) events will be livestreamed. Register now for access, and we'll send you details closer to the event.

Both in-person attendance and livestream access are free.