Where problem solvers think together
Get involved in the Claude Community to share solutions, help each other, and push the boundaries of what's possible with AI.
Claude Community Events are hosted globally by Claude Community Ambassadors. Meet others building with Claude, and keep thinking.
- Barcelona | Claude Coworking Day | Barcelona, ES
- Kagoshima | Claude Meetup | Kagoshima, JP
- Sendai | Claude Meetup | Sendai, JP
- Barcelona | Claude & Coffee (Women in Tech) / Holiday Edition | Barcelona, ES
- Claude AI for Creators and Filmmakers Bhopal | Claude Workshop | Bhopal, IN
- Fukuoka | Claude Demo Night | Fukuoka, JP
- Bangalore | Claude for Everyone | Bengaluru, IN
- Halifax Workshop | Make More Time To Be Human Using Claude | Halifax, GB
Build and lead the community you want to see.
Become a Claude Community Ambassador
Build and lead the Claude Community in your city with support from Anthropic.
Join a Claude Campus Program
Lead student-driven AI initiatives with support from Anthropic.
Share projects you've built with Claude to be considered for a feature on Claude's social channels or in its marketing.
Connect with other builders online to learn and share.
Claude Discord
Real-time help, project sharing, and active discussions with thousands of developers.
Long-form discussions, project showcases, and community knowledge that sticks around.