More help, right this way

Visit the support center to browse articles, see product details, and get answers to technical questions.

Contact sales

Our sales team can provide resources for custom support with the Claude API or with large, complex deployments. To get started now, explore our self-serve plans.

Skip the wait

Chat with our buying agent and get started in minutes.

Transform how your organization operates with Claude
