Customer stories
Over 140 million customers count on T-Mobile. T-Mobile counts on Claude.
The world’s top lawyers count on Harvey. Harvey counts on Claude.
Browse more customer stories
Explore more organizations putting Claude to work.
20 stories
Supermetrics lets marketers manage ad campaigns from a conversation with Claude
Pictet turns weeks of work into hours with Claude Code
How Miro’s champions run their week with Claude Cowork
Cyera on making Claude Cowork the front door to 40 tools
Cyera scales agentic AI across 1,500 employees with Claude Enterprise
Advantage Solutions gives frontline managers 70,000 hours back with Claude
How Blank Metal, a lean professional services firm, runs on Claude Cowork
Cox Communications drives a 7x return on AI across its B2B funnel with Claude and Accenture
Cox Communications on scaling Claude across the largest privately held telecom company in the US
Quantium scales Claude across Australia’s largest enterprises
Juno helps people with chronic illness find patterns in their symptoms with Claude
HubSpot product and marketing leaders on scaling Claude Cowork
How Brainlabs gave 1k+ marketers at its media agency an AI coworker with Claude Cowork and skills
How Satispay’s engineers write 75% of their code with Claude
How Jamf reached 89% active usage in eight weeks with Claude Enterprise in AWS Marketplace
Count on Claude
Hear from the teams who choose Claude for the work they have to get right.


