Think, hand off tasks, and code, all in one place.

Access all of Claude on desktop and mobile.

Mobile

Take Claude anywhere. Pair with the desktop app.

Claude Duet

A proactive AI agent for work.

Bring Claude to your workflow.

Start a thought here, finish anywhere. Claude remembers across your phone, desktop, and the web.

Hand a task to your desktop

Pair the desktop and mobile apps. Share a task from your phone and Claude can get started in Cowork.

Kick off a coding task from your phone

Use Remote Control on mobile to send tasks from your phone to the Claude Code CLI. Access your local dev environment or files.

Claude apps are available on all plans: Free, Pro, Max, Ultra, Team, and Enterprise. Some features are available only on paid plans.

The desktop app is always accessible from your dock and includes Quick Entry for instant access from anywhere on your system. You also get desktop extensions to connect Claude with your local tools and files.

Your conversations, projects, memory, and preferences sync across all devices when you’re signed in. In Claude Cowork, local sessions stay on-device.

Connectors let Claude work with tools like your apps and databases. Web-based connectors like Google Drive and Slack work wherever you’re using Claude: web, desktop, or mobile. On mobile, Claude can also connect to device-specific apps like Maps and iMessage. The desktop app adds desktop extensions, which are installed locally and provide access to your file system, browsers, and native applications.

Claude in Chrome is included as a connector and is ready to use once you enable it. Turn it on in any conversation and Claude can navigate, click, and fill out forms in your browser from the desktop app. Start a task without switching windows. Learn more about Claude in Chrome.

Claude Code runs directly in the desktop app. You can preview running servers, review local code changes, and monitor pull request status without leaving the app. Your work moves with you: bring a CLI conversation into the desktop app with /desktop, or continue from the web or your phone. Learn more about Claude Code.

The Claude desktop app supports standard enterprise deployment with MSIX installers (Windows) and PKG installers (Mac). You can control version updates so you test and approve them on your own timeline, get automatic SSO authentication for managed devices, and pre-approve which desktop extensions your team can access.
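To give a feel for what these installer formats look like in a rollout script, here is a minimal sketch that picks the operating system's generic install command for each one. It uses the stock tools (installer on macOS, PowerShell's Add-AppxProvisionedPackage on Windows). The function name and installer file names are hypothetical, and this is not an official deployment procedure.

```python
from pathlib import PurePath


def install_command(package: str) -> list:
    """Hypothetical helper: build (but do not run) an install command."""
    suffix = PurePath(package).suffix.lower()
    if suffix == ".pkg":
        # Built-in macOS installer; targeting "/" requires root privileges.
        return ["installer", "-pkg", package, "-target", "/"]
    if suffix == ".msix":
        # Inside a single-quoted PowerShell string, a quote is escaped by doubling it.
        quoted = package.replace("'", "''")
        # Add-AppxProvisionedPackage stages the app machine-wide for every user;
        # run it from an elevated PowerShell session.
        return ["powershell", "-NoProfile", "-Command",
                f"Add-AppxProvisionedPackage -Online -PackagePath '{quoted}' -SkipLicense -Regions 'all'"]
    raise ValueError(f"unsupported installer type: {suffix}")


if __name__ == "__main__":
    # Hypothetical file names; substitute the installers you downloaded.
    for name in ("claude-example.pkg", "claude-example.msix"):
        print(install_command(name))
```

Building the command separately from running it lets you review or log it first.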

Visit our Help Center for setup guides, troubleshooting, and system requirements.

Claude Desktop for Linux is in beta and supports Ubuntu and Debian (x64 and arm64). Support for additional distributions is planned.
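If you want to see whether a machine matches that list before installing, a rough check might look like this. It assumes the distribution is identified by the ID field in /etc/os-release and that x64 and arm64 correspond to the kernel names x86_64 and aarch64. The helper names are hypothetical, and minimum release versions are not checked.

```python
import platform
from pathlib import Path

LISTED_DISTROS = {"ubuntu", "debian"}
# Assumption: x64 and arm64 map to these kernel architecture names.
LISTED_MACHINES = {"x86_64", "aarch64"}


def read_distro_id(os_release: str) -> str:
    """Hypothetical helper: return the ID value from os-release text."""
    for line in os_release.splitlines():
        key, sep, value = line.partition("=")
        if sep and key == "ID":
            return value.strip().strip("\"'")
    return "linux"  # default value when ID is not set


def matches_listed_support(os_release: str, machine: str) -> bool:
    """Hypothetical helper: True if both distro and architecture are listed."""
    return (read_distro_id(os_release) in LISTED_DISTROS
            and machine in LISTED_MACHINES)


if __name__ == "__main__":
    path = Path("/etc/os-release")
    # Treat a missing file as an unknown distribution.
    text = path.read_text() if path.exists() else ""
    print("Listed platform:", matches_listed_support(text, platform.machine()))
```

The check looks only at ID, not ID_LIKE, so derivatives of Ubuntu or Debian are reported as unlisted.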

Chat is available on all plans, including Free. Claude Code and Claude Cowork are available on Pro, Max, Ultra, Team, and Enterprise.

Most features are available on Linux. Claude Code, Claude Cowork, and Chat are all available at launch. Computer Use is not yet available on Linux but is coming soon. Dictation is also not available in this release. The Quick Entry global hotkey works on X11; on native Wayland it requires the desktop's GlobalShortcuts portal.
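To estimate whether the Quick Entry hotkey should work in your session, you could check the display server and, on Wayland, look for the portal over D-Bus. This is a sketch, not how the app itself detects support. It assumes XDG_SESSION_TYPE is set, that systemd's busctl is installed, and that the portal in question is the org.freedesktop.portal.GlobalShortcuts interface. The helper names are hypothetical.

```python
import os
import subprocess


def has_global_shortcuts_portal() -> bool:
    """Hypothetical helper: ask the session bus for the portal's version."""
    cmd = [
        "busctl", "--user", "get-property",
        "org.freedesktop.portal.Desktop",
        "/org/freedesktop/portal/desktop",
        # Assumption: this is the interface the hotkey depends on.
        "org.freedesktop.portal.GlobalShortcuts",
        "version",
    ]
    try:
        result = subprocess.run(cmd, capture_output=True, timeout=10)
    except (FileNotFoundError, subprocess.TimeoutExpired):
        return False  # busctl is missing or the bus did not answer in time
    # A nonzero exit code means the property could not be read.
    return result.returncode == 0


def quick_entry_expected(session_type, portal_check=has_global_shortcuts_portal):
    """Hypothetical helper: True/False, or None for an unknown session type."""
    if session_type == "x11":
        return True  # no portal needed on X11
    if session_type == "wayland":
        return portal_check()  # only query D-Bus when it matters
    return None


if __name__ == "__main__":
    session = os.environ.get("XDG_SESSION_TYPE", "")
    print("Quick Entry hotkey expected:", quick_entry_expected(session))
```

A positive result only suggests the portal is exposed; your desktop may still ask you to confirm the shortcut.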

Claude Science access is now in Claude. Learn how to add your projects.