Switch to Claude without starting over
Bring your preferences and context from other AI providers to Claude. Paste them in once, and Claude updates its memory and picks up right where you left off.

Import what matters in under a minute
You’ve spent months teaching another AI how you work. That context shouldn’t disappear just because you want to try something new. Claude can import what matters, so your first conversation feels like your hundredth.
Step 1
Copy and paste the provided prompt into a chat with any AI provider. It’s written specifically to help you get all of your context in one chat.
Step 2
Copy the response you get back and paste it into Claude’s memory settings. That’s it! Claude will update its memory, and you’re good to go.

Memory that understands how you work
Claude learns your preferences across conversations, keeps each project’s context separate so one doesn’t bleed into another, and lets you see and edit everything it remembers.

Your AI should know you from day one
You can try Claude on the free plan, import your memory when you’re ready, and see for yourself.