Claude Marketplace
Everything teams need to add (browse plugins), buy (explore agents and products), and scale (find service partners) with Claude
Add plugins
Connect your apps, data and tools to Claude.
Buy agents and products
Purchase Claude-powered software from our partners.
Scale with service partners
Bring in certified experts to help you implement and scale Claude.
Add the apps, data and tools your teams use every day.
Most popular
The plugins teams reach for first.
- Google Drive: Search, read, and upload files instantly
- Gmail: Draft replies, summarize threads, & search your inbox
- Google Calendar: Manage your schedule and coordinate meetings effortlessly
- Microsoft 365: Access SharePoint, OneDrive, Outlook, and Teams directly in Claude
- Canva: Search, create, autofill, and export Canva designs
- Slack: Send messages, create canvases, and fetch Slack data
- Notion: Connect your Notion workspace to search, update, and power workflows across tools
- Atlassian: Search, read and update Jira, Confluence, Bitbucket, Loom and other Atlassian apps with your existing Atlassian permissions
- Figma: Generate diagrams and better code from Figma context
- Supabase: Manage databases, authentication, and storage
Trending now
Fast-growing plugins this week.
- Goony: Plans your whole week (classes, deadlines, gym, shifts, plans with friends) right from your chat with Claude.
Salesforce in Claude
Bring Salesforce data and intelligence into every conversation.
Claude-powered legal, finance, and engineering tools that can count toward your existing Anthropic commitment.

- Grok Build: Build your AI software factory with the platform trusted by the world’s most demanding engineering organizations.
- Datadog Agent Observability: Ship and run production-grade AI agents with confidence across your entire app stack.
- Checkmarx: Find, prioritize, and fix vulnerabilities faster, with Claude-powered agents built for security and engineering teams.
- Chainguard: Secure your software supply chain with Chainguard, the trusted source for open source, built for engineers and AI agents.
- Cyera: Trust everything your AI can see and do. Secure your agents from the data layer up.
Consulting partners and system integrators from the Claude Partner Network to help you build your AI strategy and successfully implement Claude.
Bring it to the Claude Marketplace
Publish a plugin, list an agent or product, or join the partner network.