Claude Marketplace
Have an existing Anthropic commitment? Talk to your account team to start using it across Claude-powered solutions from our customers.
Looking to sell on Marketplace instead? Apply as a partner.
The Claude Marketplace features Claude-powered tools for enterprise customers. It lets organizations use some of their existing Anthropic commitment to purchase solutions from our customers, which simplifies procurement and consolidates AI spend.
If your organization has an existing Anthropic spend commitment, you can apply some of it towards Claude-powered partner solutions. Reach out to your Anthropic account team to get started.