Offer your solution on the Claude Marketplace

Building a product powered by Claude? Register your interest to join the partner waitlist.

Looking to buy through the Marketplace instead? Submit a request to buy.

FAQ

The Claude Marketplace features Claude-powered tools for enterprise customers. It lets organizations use part of their existing Anthropic commitment to purchase solutions from our customers, which simplifies procurement and consolidates AI spend.

We're looking for companies building Claude-powered products designed for the security, scale, and compliance needs of enterprise customers. Apply through the partner waitlist, and our team will follow up to discuss eligibility and next steps.
