Office Hours with Boris Cherny

The best engineering teams are rethinking how they work with AI. Boris Cherny talks with technical leaders to uncover what’s changing for their teams, from how they build with Claude Code to how they design their organizations and adapt their workflows.

Featuring

  • Praveen Neppalli Naga

    Chief Technology Officer

Uber ships 65,000 diffs a week, and an AI reviewer sees 90% of them. CTO Praveen Neppalli Naga tells Boris Cherny how Uber got there: it started with a few small experiments, had its best engineers coach others, and matched each task to the right Claude model.

“We spent the last 10 years building infrastructure based on human volume. It’s not going to scale for the volume of agent diffs that’s going to follow.”

Praveen Neppalli Naga, Chief Technology Officer

Featuring

  • Muralidhar Krishnaprasad

    President and CTO

  • Richard Pack

    Distinguished Architect

Salesforce reached 80 to 90% API coverage across its decades-old products in months instead of a year. CTO Muralidhar Krishnaprasad and Distinguished Architect Richard Pack explain how thousands of engineers now run teams of agents with Claude Code, why they score “effective output” over lines of code, and how guardrails let them ship faster with fewer bugs.

“In a matter of a month or two we could clearly see the output go up 2x, with quality being higher. It’s not 2x more bugs or 2x more issues.”

Muralidhar Krishnaprasad, President and CTO

Featuring

  • Mikhail Parakhin

    Chief Technology Officer

Shopify CTO Mikhail Parakhin explains why the real payoff of working with Claude is doing what wasn’t possible before. He talks about finally solving a problem he had chased for seven years, how Shopify built a prediction system to help merchants succeed, and his rule for spending on AI: use cheaper models to save money in production, and invest in development.

“I came up with a solution to a problem that for seven years I’ve been trying to solve … I cannot solve it without the model, but the model cannot solve it without me either.”

Mikhail Parakhin, Chief Technology Officer

Featuring

  • Patrick Collison

    Chief Executive Officer

About 36% of Stripe’s pull requests now start as a prompt, with Claude Code doing the work in an isolated dev box. Patrick Collison explains how Stripe maintains five and a half nines of reliability, how one engineer merged 600 AI-written pull requests in six months with a single revert, and why he expects AI to raise the quality of Stripe’s code.

“Stripe operates with five and a half nines of reliability. At the same time, we want to be developing and launching new products and features extremely quickly.”

Patrick Collison, Chief Executive Officer
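
For a rough sense of scale, “five and a half nines” can be turned into a yearly downtime budget. This is a back-of-the-envelope sketch, not Stripe’s own definition: it assumes reliability is measured as uptime over a 365-day year, and the symbols A (availability), T (minutes per year), and D (allowed downtime) are introduced here only for illustration. The phrase can be read either as 99.9995% or as an unavailability of 10 to the power of −5.5, so both readings are shown.

$$
% Assumption: reliability is measured as uptime over a 365-day year
\begin{aligned}
T &= 365 \times 24 \times 60 = 525{,}600 \ \text{min} \\
D &= (1 - A)\,T \\
A = 0.999995 \;&\Rightarrow\; D = 5 \times 10^{-6} \times 525{,}600 \approx 2.6 \ \text{min} \\
A = 1 - 10^{-5.5} \;&\Rightarrow\; D \approx 3.16 \times 10^{-6} \times 525{,}600 \approx 1.7 \ \text{min}
\end{aligned}
$$

Under either reading, the budget comes to less than three minutes a year.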

Featuring

  • Rahul Sengottuvelu

    Chief Technology Officer

  • Austin Ray

    Staff Software Engineer

Ramp runs agents across its entire engineering lifecycle: writing code, reviewing it, monitoring production, and root-causing incidents. Boris Cherny sat down with CTO Rahul Sengottuvelu and Staff Software Engineer Austin Ray to talk about Claude Code setups, loops versus dynamic workflows, and building with future models in mind.

“We’ve tried to build for what comes three to six months down the line, because when you’re building for what’s available today, it might already be too late by the time you ship.”

Rahul Sengottuvelu, Chief Technology Officer

Featuring

  • Niklas Gustavsson

    Chief Architect and VP of Engineering

At Spotify, employees can describe an idea and have Claude build a working prototype in an hour or two. VP of Engineering Niklas Gustavsson walked us through it.

“I found myself not using an IDE anymore. The way that I was working had completely changed. A change that I had not seen in the 30 years that I’ve been doing this type of work.”

Niklas Gustavsson, Chief Architect and VP of Engineering

Featuring

  • Andy Fang

    Co-founder and CTO

DoorDash runs Claude Code across the entire company and recently gave every one of its 4,000 employees access to Cowork. Boris Cherny, who created Claude Code at Anthropic, sat down with DoorDash co-founder Andy Fang to talk about how Fang is delivering customer value faster by raising AI fluency across the company.

“It wasn’t until I was using Claude Code that I was shipping production code again. I had a major comeback.”

Andy Fang, Co-founder and CTO

Stay tuned