Claude Partner Network

Build the enterprise AI practice your customers are asking for, with the training, technical support, and co-investment to back it up.

Join the network

Apply to the Claude Partner Network.

Partner Portal

Already working with Anthropic? Log in to access resources, templates, and playbooks.

Get Claude certified

Visit Anthropic Academy to earn your Claude certification.

Cloud partners

Many of the world's leading companies access frontier Claude models on AWS, Google Cloud, and Microsoft.

Services and reseller partner directory

Explore our network of services partners and resellers who help businesses buy, deploy, and build with Claude.

Powered by Claude directory

See the list of businesses that use Claude to build better, faster, and safer product experiences for their customers.

Plugins

Claude can work with your tools, databases, and applications to give you more relevant responses. Choose from a variety of plugins, powered by the Model Context Protocol (MCP).