*Usage limits apply. How fast you reach a limit depends on the model you use, how long your chats are, and how large your files are.
‡No 5-hour limit for verified accounts.
§Claude Duet availability depends on your billing country.
Prices shown don’t include applicable tax. Prices and plans are subject to change at Anthropic’s discretion.

Features and capabilities

| Features | Free | Pro | Max | Ultra |
|---|---|---|---|---|
| Chat on web, iOS, Android, and desktop | Yes | Yes | Yes | Yes |
| Hand off and schedule tasks | No | Yes | Yes | Yes |
| Create Artifacts | Yes | Yes | Yes | Yes |
| Claude Data | No | Yes | Yes | Yes |
| Claude Design | Yes | Yes | Yes | Yes |
| Claude Docs | Yes | Yes | Yes | Yes |
| Claude Motion | No | No | No | No |
| Claude Sheets | Yes | Yes | Yes | Yes |
| Claude Slides | Yes | Yes | Yes | Yes |
| Claude Whiteboards | Yes | Yes | Yes | Yes |
| Claude Code | No | Yes | Yes | Yes |
| Claude Duet§ (new) | No | Yes | Yes | Yes |
| Claude for Google Workspace (beta) | No | Yes | Yes | Yes |
| Claude for Microsoft 365 | No | Yes | Yes | Yes |
| Claude for Microsoft Outlook | No | Yes | Yes | Yes |
| Claude in Chrome | No | Yes | Yes | Yes |
| Claude Science | No | Yes | Yes | Yes |
| Claude Tag | No | No | No | No |
| Connectors | Yes | Yes | Yes | Yes |
| Create and edit files with code execution | Yes | Yes | Yes | Yes |
| Desktop extensions | Yes | Yes | Yes | Yes |
| Enterprise search | No | No | No | No |
| Incognito chats | Yes | Yes | Yes | Yes |
| Memory | Yes | Yes | Yes | Yes |
| Project sharing and collaboration | No | No | No | No |
| Projects | Up to 5 | Yes | Yes | Yes |
| Research | No | Yes | Yes | Yes |
| Skills | Yes | Yes | Yes | Yes |
| User preferences | Yes | Yes | Yes | Yes |
| Voice mode | Yes | Yes | Yes | Yes |
| Web search | Yes | Yes | Yes | Yes |

Models and usage

| Features | Free | Pro | Max | Ultra |
|---|---|---|---|---|
| Usage limit every 5 hours | Limited | 1x | 5x | No 5-hour limit‡ |
| Usage limit every week | Limited | 1x | 5x | 10x |
| Fable | No | Usage credits | 50% of weekly limits* | 50% of weekly limits* |
| Opus | No | Yes | Yes | Yes |
| Sonnet | Yes | Yes | Yes | Yes |
| Haiku | Yes | Yes | Yes | Yes |
| Context window | Up to 1M tokens (varies by model) | Up to 1M tokens (varies by model) | Up to 1M tokens (varies by model) | Up to 1M tokens (varies by model) |
| Usage credits | No | Yes | Yes | Yes |
| Monthly API credits† (new) | No | No | $100/month | $200/month |
| Priority access at high-traffic times | No | No | Yes | Yes |
| Organization-level spend controls | No | No | No | No |
| Model training | Opt-out | Opt-out | Opt-out | Opt-out |
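
The limits in this table are multiples of the Pro plan (1x), and the size of that baseline isn't stated here. The minimal sketch below shows how the multipliers could translate into allowances. It assumes a hypothetical baseline in arbitrary usage units, a verified Ultra account, and that "50% of weekly limits" means half of the plan's weekly allowance. The names `Plan`, `PLANS`, and `limits` are hypothetical.

```python
from dataclasses import dataclass
from typing import Optional


@dataclass(frozen=True)
class Plan:
    """Hypothetical record holding one column of the table."""
    five_hour_multiplier: Optional[int]  # None: no 5-hour limit
    weekly_multiplier: int
    fable_share: Optional[float]  # None: Fable is paid with usage credits


PLANS = {
    "Pro": Plan(1, 1, None),
    "Max": Plan(5, 5, 0.5),
    "Ultra": Plan(None, 10, 0.5),  # assumes a verified account
}


def limits(name: str, pro_five_hour: int, pro_weekly: int) -> dict:
    """Scale an assumed Pro (1x) baseline by the plan's multipliers."""
    plan = PLANS[name]
    weekly = pro_weekly * plan.weekly_multiplier
    five_hour = None
    if plan.five_hour_multiplier is not None:
        five_hour = pro_five_hour * plan.five_hour_multiplier
    fable = None
    if plan.fable_share is not None:
        # Assumption: the share applies to the plan's own weekly allowance.
        fable = weekly * plan.fable_share
    return {"five_hour": five_hour, "weekly": weekly, "fable_weekly": fable}


# The baseline values 100 and 1000 are placeholders, not published limits.
print(limits("Max", 100, 1000))
# {'five_hour': 500, 'weekly': 5000, 'fable_weekly': 2500.0}
```

The Free plan is left out because the table lists its limits only as "Limited", with no multiplier.
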

Security and administration

| Features | Free | Pro | Max | Ultra |
|---|---|---|---|---|
| Single sign-on (SSO) and domain capture | No | No | No | No |
| Central billing and administration | No | No | No | No |
| Admin controls for remote and local connectors | No | No | No | No |
| Enterprise deployment for the Claude desktop app | No | No | No | No |
| Role-based access | No | No | No | No |
| System for Cross-domain Identity Management (SCIM) | No | No | No | No |
| Audit logs | No | No | No | No |
| Usage analytics | No | No | No | No |
| Compliance API | No | No | No | No |
| HIPAA-ready offering | No | No | No | No |
| Custom data retention controls | No | No | No | No |
| Organization-wide skills deployment | No | No | No | No |

Payment options

| Features | Free | Pro | Max | Ultra |
|---|---|---|---|---|
| Credit card | n/a | Yes | Yes | Yes |
| ACH | No | No | No | No |
| Invoicing / net terms | No | No | No | No |
| Billing cycle | n/a | Monthly and annual | Monthly | Monthly |
| Adding seats midterm | n/a | n/a | n/a | n/a |

Features and capabilities

| Features | Team | Enterprise (self-serve) | Enterprise (sales-assisted) |
|---|---|---|---|
| Chat on web, iOS, Android, and desktop | Yes | Yes | Yes |
| Create Artifacts | Yes | Yes | Yes |
| Claude Data | Yes | Yes | Yes |
| Claude Design | Yes | Yes | Yes |
| Claude Docs | Yes | Yes | Yes |
| Claude Motion | Yes | Yes | Yes |
| Claude Sheets | Yes | Yes | Yes |
| Claude Slides | Yes | Yes | Yes |
| Claude Whiteboards | Yes | Yes | Yes |
| Claude Code | Yes | Yes | Yes |
| Claude Duet§ (new) | Yes | Private beta | Private beta |
| Claude for Google Workspace (beta) | Yes | Yes | Yes |
| Claude for Microsoft 365 | Yes | Yes | Yes |
| Claude for Microsoft Outlook | Yes | Yes | Yes |
| Claude in Chrome | Yes | Yes | Yes |
| Claude Science | Yes | Yes | Yes |
| Claude Security | No | Yes | Yes |
| Claude Tag | Yes | Yes | Yes |
| Connectors | Yes | Yes | Yes |
| Create and edit files with code execution | Yes | Yes | Yes |
| Desktop extensions | Yes | Yes | Yes |
| Enterprise search | Yes | Yes | Yes |
| Incognito chats | Yes | Yes | Yes |
| Memory | Yes | Yes | Yes |
| Project sharing and collaboration | Yes | Yes | Yes |
| Projects | Yes | Yes | Yes |
| Research | Yes | Yes | Yes |
| Skills | Yes | Yes | Yes |
| User preferences | Yes | Yes | Yes |
| Voice mode | Yes | Yes | Yes |
| Web search | Yes | Yes | Yes |

Models and usage

| Features | Team | Enterprise (self-serve) | Enterprise (sales-assisted) |
|---|---|---|---|
| Fable | 50% of weekly limits* on premium seats | Yes | Yes |
| Opus | Yes | Yes | Yes |
| Sonnet | Yes | Yes | Yes |
| Haiku | Yes | Yes | Yes |
| Context window | Up to 1M tokens (varies by model) | Up to 1M tokens (varies by model) | Up to 1M tokens (varies by model) |
| Usage credits | Yes | n/a | n/a |
| Monthly API credits† (new) | Up to $500/month | No | No |
| Priority access at high-traffic times | Yes | Yes | Yes |
| Spend controls | Yes | Yes | Yes |
| Model training | None by default | None by default | None by default |

Security and administration

| Features | Team | Enterprise (self-serve) | Enterprise (sales-assisted) |
|---|---|---|---|
| Single sign-on (SSO) | Yes | Yes | Yes |
| Domain verification | Yes | Yes | Yes |
| Restrict organization creation | Yes | Yes | Yes |
| Migrate accounts using your domains | No | Yes | Yes |
| Central billing and administration | Yes | Yes | Yes |
| Admin controls for remote and local connectors | Yes | Yes | Yes |
| Enterprise deployment for the Claude desktop app | Yes | Yes | Yes |
| Usage analytics | Yes | Yes | Yes |
| Organization-wide skills deployment | Yes | Yes | Yes |
| Domain capture | No | Yes | Yes |
| Role-based access | No | Yes | Yes |
| System for Cross-domain Identity Management (SCIM) | No | Yes | Yes |
| Audit logs | No | Yes | Yes |
| Compliance API | No | Yes | Yes |
| Custom data retention controls | No | Yes | Yes |
| Set organization instructions | Yes | Yes | Yes |
| HIPAA-ready offering | No | Yes | Yes |
| Inference hooks | No | Yes | Yes |
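
One way to read this table is as a filter: list the controls you need, then keep the plans that offer all of them. The minimal sketch below copies four rows from the table. The names `COLUMNS`, `SECURITY`, and `plans_with`, along with the shortened row labels, are hypothetical.

```python
# Hypothetical names; the Yes/No values are copied from the table above.
COLUMNS = ("Team", "Enterprise (self-serve)", "Enterprise (sales-assisted)")
SECURITY = {
    "SSO": (True, True, True),
    "Usage analytics": (True, True, True),
    "SCIM": (False, True, True),
    "Audit logs": (False, True, True),
}


def plans_with(required: list) -> list:
    """Return the plans whose column is Yes for every required feature."""
    return [
        plan
        for index, plan in enumerate(COLUMNS)
        if all(SECURITY[feature][index] for feature in required)
    ]


print(plans_with(["SSO", "Audit logs"]))
# ['Enterprise (self-serve)', 'Enterprise (sales-assisted)']
```
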

Partnership

| Features | Team | Enterprise (self-serve) | Enterprise (sales-assisted) |
|---|---|---|---|
| AWS Marketplace availability | No | No | Yes |
| Consultation | No | No | Yes |
| Tiered incentives on committed spend | No | No | Yes |
| Trials | No | No | Yes |
| Customer success support at certain spend thresholds | No | No | Yes |

Payment options

| Features | Team | Enterprise (self-serve) | Enterprise (sales-assisted) |
|---|---|---|---|
| Credit card | Yes | Yes | Yes |
| ACH | No | Yes | Yes |
| Invoicing / net terms | No | No | Yes |
| Billing cycle | Monthly and annual | Annual | Annual |
| Adding seats midterm | Yes | Yes | Yes |

Latest models
For workloads that need to run in the US, US-only inference is available at 1.1x standard pricing for input and output tokens.
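
Because the same 1.1x multiplier applies to input and output tokens, it raises the token cost of a request by 10%. The minimal sketch below shows the arithmetic, with prices quoted per million tokens. The $2 and $10 rates are the published prices for Claude Sonnet 5.6, and `token_cost` and its parameters are hypothetical.

```python
from decimal import Decimal

US_ONLY_MULTIPLIER = Decimal("1.1")
TOKENS_PER_UNIT = Decimal(1_000_000)  # per-million-token pricing


def token_cost(input_tokens: int, output_tokens: int,
               input_price: Decimal, output_price: Decimal,
               us_only: bool = False) -> Decimal:
    """Hypothetical helper: dollar cost of input plus output tokens."""
    base = (input_tokens * input_price
            + output_tokens * output_price) / TOKENS_PER_UNIT
    return base * US_ONLY_MULTIPLIER if us_only else base


# Claude Sonnet 5.6 rates: $2 per million input tokens, $10 per million output tokens.
standard = token_cost(1_000_000, 200_000, Decimal("2"), Decimal("10"))
us = token_cost(1_000_000, 200_000, Decimal("2"), Decimal("10"), us_only=True)
print(f"{standard:.2f} {us:.2f}")  # 4.00 4.40
```

`Decimal` avoids the binary rounding error that a `float` value of 1.1 would introduce into dollar amounts.
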
Get speeds up to 2.5x faster with fast mode for Opus 5.5 and Fable 5.2, at 2x standard pricing.
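
The 2x price is fixed, while 2.5x is an upper bound on speed. The minimal sketch below estimates the trade-off for one job, where the speedup applies to output tokens per second, that is, to the time spent generating output. The $4 token cost and 50 seconds of output generation are placeholders, and `fast_mode_estimate` is a hypothetical name.

```python
FAST_PRICE_MULTIPLIER = 2.0
MAX_SPEEDUP = 2.5


def fast_mode_estimate(standard_cost: float, standard_seconds: float,
                       speedup: float = MAX_SPEEDUP) -> tuple:
    """Hypothetical helper: return (token cost, output-generation seconds) for a job in fast mode."""
    if not 1.0 <= speedup <= MAX_SPEEDUP:
        raise ValueError("speedup must be between 1.0 and 2.5")
    # The speedup is in output tokens per second, so it shortens output generation time.
    return standard_cost * FAST_PRICE_MULTIPLIER, standard_seconds / speedup


# Placeholder job: $4 of tokens and 50 seconds of output generation at standard speed.
print(fast_mode_estimate(4.0, 50.0))               # (8.0, 20.0)
print(fast_mode_estimate(4.0, 50.0, speedup=2.0))  # (8.0, 25.0)
```
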
Prompt caching pricing reflects a 5-minute time to live (TTL). Learn about extended prompt caching.
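
A TTL determines how long cached content stays reusable, so the spacing between requests affects how often the cache is hit. The minimal sketch below is a generic TTL model, not the service's implementation. It assumes every request reuses the same prompt prefix, each use restarts the 5-minute timer, and an entry expires at exactly 300 seconds. The name `cache_hits` and the timestamps are hypothetical.

```python
TTL_SECONDS = 5 * 60


def cache_hits(request_times: list, ttl: int = TTL_SECONDS) -> list:
    """Hypothetical helper: True where a request finds a live cache entry.

    request_times holds ascending timestamps in seconds.
    """
    hits = []
    last_used = None
    for now in request_times:
        hits.append(last_used is not None and now - last_used < ttl)
        # Assumption: a miss writes the entry and a hit refreshes its timer.
        last_used = now
    return hits


print(cache_hits([0, 120, 400, 800]))  # [False, True, True, False]
```

In this model the request at 400 seconds hits because only 280 seconds have passed since the previous use, while the 400-second gap before the last request exceeds the TTL.
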
Pricing for Claude Platform features
Get more out of Claude with advanced features and capabilities.