The most driven founders are problem solvers. What keeps them building on Claude is a partnership that scales with their ambitions. Watch their unscripted conversations with the Anthropic engineers deeply embedded in their work.

Featuring

  • Michael Truell

    Co-founder and CEO

Michael Truell started coding at 12 and fell in love with building without barriers. He's been chasing that feeling ever since, and Cursor exists to give it to everyone who writes code. The AI-native coding platform helps engineers and less technical builders ship quality code through agents. Two years ago, Cursor was just 15 people in a room. Now it's 700, serving over 60% of Fortune 500 companies. Cursor has worked with Anthropic for most of that run, and the two have grown alongside each other, each pushing the other forward.

“One of the things we really appreciated about Anthropic is how committed the company is to principles. It extends to how you serve customers.”

Michael Truell, Co-founder and CEO

Featuring

  • Max Junestrand

    Co-founder and CEO

Legora is the AI-native operating system where legal teams can autonomously plan, execute, review, and complete complex legal work end-to-end. Max Junestrand says interpreting law is one of the oldest jobs in the world, and today he’s approaching that role with a sense of responsibility. In an industry where earlier technology shifts changed ways of working only incrementally, Max is making a strategic bet that every new model release “raises the tide” significantly. Legora’s goal is to build the boats for everyone else. With Anthropic, Legora is shaping what the industry can look like when the next tide comes in.

“We’re thinking a lot about how to build the boats on top of that rising tide so that our system gets better with every new model released.”

Max Junestrand, Co-founder and CEO

Featuring

  • Anton Osika

    Co-founder and CEO

Anton Osika thinks moving fast and doing it right are the same job. His company, Lovable, lets anyone build software through conversation, no engineering team required. Two months after launch, millions of people were already on the platform. Anton's working thesis is that the most underrated advantage in AI is trust, and that earning it requires craft, care, and obsession. Partnering with Anthropic has been central to that bet: dedicated people embedded in Lovable's work, building together.

“My advice to founders working with Anthropic would be to dig into a partnership, ask for help, and spend time with the team. These are humans who really care.”

Anton Osika, Co-founder and CEO

Featuring

  • Michele Catasta

    President & Head of AI

At 16, Michele Catasta set out to make software open to everyone. What followed was a decade of research at Stanford and Google on training state-of-the-art models, all in service of that goal. A pioneer in agentic building, he joined Replit, the place where anyone can take an idea and build it in natural language, with no coding experience required. Over 50 million users are doing exactly that, many discovering for the first time that they have permission to build.

None of it works without the right model. Replit chose Claude in early 2024 for its coding capabilities, and that decision has evolved into a partnership. Anthropic brings Replit in on early research previews, Replit builds against what's coming, and when a new model ships, Replit ships the same day.

“To remove the barrier of entry to coding, the model makes the difference. Anthropic continues to have the best coding models on the market.”

Michele Catasta, President & Head of AI

Featuring

  • Scott Wu

    Co-founder and CEO

Scott Wu was world champion of competitive programming at 17. For years he wondered whether AI would ever do what he could. Now he runs Cognition, the team behind the first AI software engineer. Cognition had spent months trading notes with the Anthropic team by the time it got early access to a new Claude model. Scott ran the model against Cognition's toughest benchmark. It held up. After that, the partnership deepened.

“The models Anthropic built have been pretty clearly ahead of the curve. Engineers are going three, five times faster — and just shipping so much more.”

Scott Wu, Co-founder and CEO

Featuring

  • Kay Zhu

    Co-founder and CTO

Kay Zhu built Genspark on a belief he lives by at home: that AI should free people to follow their hearts. With Kay's full support, his teenage son is studying commercial dance instead of computer science. As co-founder and CTO, Kay aims to make that freedom possible at scale with Genspark's all-in-one AI workspace for business. In a market moving this fast, anyone can build, but Kay believes the team is what makes the difference. He chose Claude for its reasoning capabilities and found something beyond the model: a close partnership with Anthropic that let him take Genspark further than he could alone.

“With every other model, we had to predefine every step. Anthropic’s model changed everything about how we build.”

Kay Zhu, Co-founder and CTO

The Claude Startups Program gives founders credits to build on the best models, plus community and resources to support their growth.