
Introducing Agent Skills, a new way to build specialized agents using files and folders.
Turn your expertise, procedures, and best practices into reusable capabilities so Claude can apply them automatically, every time.
Skills tell Claude how you want documents created, data analyzed, and workflows automated, so your outputs stay consistent.
Package your company’s procedures, best practices, and institutional knowledge so teams work consistently and new members get expert-level results from day one.
The same skill runs across Claude.ai, Claude Code, and the API, with no per-platform changes.
Combine skills for multi-step workflows. Claude uses the skills a task needs, when it needs them, with no manual selection required.
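
To make that concrete, here is a minimal sketch of one request pulling in several skills while leaving the rest unused. The catalog entries, their trigger words, and the `compose` helper are all hypothetical, and simple word matching stands in for Claude's own judgment about which skills apply.

```python
import re

# Hypothetical catalog: skill name -> (trigger words, instructions).
CATALOG = {
    "data-analysis": ({"analyze", "spreadsheet"}, "Summarize trends before details."),
    "slide-deck": ({"slides", "presentation"}, "Keep one idea per slide."),
    "team-newsletter": ({"newsletter", "faq"}, "Use the company formats."),
}


def compose(request: str) -> dict:
    """Return instructions for only the skills the request touches.

    Assumption: word overlap is a stand-in for Claude's actual selection.
    """
    words = set(re.findall(r"[a-z]+", request.lower()))
    return {
        name: instructions
        for name, (triggers, instructions) in CATALOG.items()
        if triggers & words
    }


print(list(compose("Analyze the sales spreadsheet and build slides")))
# ['data-analysis', 'slide-deck']
```
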
Claude comes with built-in skills for common workflows. You can add your organization’s procedures, or build your own from scratch.
- Built-in skills: Claude handles the essentials every team needs.
- Organization skills: package your organization’s knowledge so everyone gets consistent results.
- Personal skills: create skills for how you personally work.

Describe what you want, and Claude generates the folder structure, formats the SKILL.md file, and bundles your resources. For example, this SKILL.md defines a skill for writing internal communications:

---
name: internal-comms
description: A set of resources to help me write all kinds of internal communications, using the formats that my company likes to use. Claude should use this skill whenever asked to write some sort of internal communications (status reports, leadership updates, 3P updates, company newsletters, FAQs, incident reports, project updates, etc.).
license: Complete terms in LICENSE.txt
---

## When to use this skill
To write internal communications, use this skill for:
- 3P updates (Progress, Plans, Problems)
- Company newsletters
- FAQ responses
- Status reports
- Leadership updates
- Project updates
- Incident reports

## How to use this skill

To write any internal communication:

1. **Identify the communication type** from the request
2. **Load the appropriate guideline file** from the `examples/` directory:
    - `examples/3p-updates.md` - For Progress/Plans/Problems team updates
    - `examples/company-newsletter.md` - For company-wide newsletters
    - `examples/faq-answers.md` - For answering frequently asked questions
    - `examples/general-comms.md` - For anything else that doesn't explicitly match one of the above
3. **Follow the specific instructions** in that file for formatting, tone, and content gathering

If the communication type doesn't match any existing guideline, ask for clarification or more context about the desired format.

## Keywords
3P updates, company newsletter, company comms, weekly update, faqs, common questions, updates, internal comms
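
Claude follows these instructions as written, so the skill needs no routing code. Still, the decision the steps above describe can be sketched as a small function. The file paths come from the SKILL.md; the trigger phrases and the `pick_guideline` helper are hypothetical, and treating the other listed communication types as `general-comms.md` requests is one possible reading of the instructions.

```python
from typing import Optional

# Paths are from the SKILL.md; the trigger phrases are assumptions.
GUIDELINES = {
    "examples/3p-updates.md": ("3p", "progress, plans"),
    "examples/company-newsletter.md": ("newsletter",),
    "examples/faq-answers.md": ("faq", "common questions"),
}

# Assumption: listed types without their own file use the general guideline.
FALLBACK = "examples/general-comms.md"
OTHER_TYPES = (
    "status report",
    "leadership update",
    "project update",
    "incident report",
)


def pick_guideline(request: str) -> Optional[str]:
    """Hypothetical helper: return a guideline path, or None to ask for clarification."""
    text = request.lower()
    for path, triggers in GUIDELINES.items():
        if any(trigger in text for trigger in triggers):
            return path
    if any(kind in text for kind in OTHER_TYPES):
        return FALLBACK
    return None


print(pick_guideline("Draft the March newsletter"))  # examples/company-newsletter.md
print(pick_guideline("Write an incident report"))    # examples/general-comms.md
print(pick_guideline("Write a poem"))                # None
```

Keeping each format in its own file means only the matching guideline has to be read for a given request.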

For developers who want full control, a skill is just a folder with a SKILL.md file containing instructions in Markdown. Add reference files, executable scripts, or any other code Claude needs to do the job.
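
As a minimal sketch of that layout, the script below writes a skill folder by hand, reusing the `name` and `description` frontmatter fields from the `internal-comms` example. The `create_skill` helper, the `release-notes` skill, and its bundled file names (including the `scripts/` directory) are hypothetical.

```python
import json
import tempfile
from pathlib import Path


def create_skill(root: Path, name: str, description: str, body: str, resources: dict) -> Path:
    """Hypothetical helper: write SKILL.md plus any bundled files under root/name."""
    skill_dir = root / name
    skill_dir.mkdir(parents=True)

    # Quote the description so a colon in the text cannot break the YAML frontmatter.
    quoted = json.dumps(description, ensure_ascii=False)
    frontmatter = f"---\nname: {name}\ndescription: {quoted}\n---\n"
    (skill_dir / "SKILL.md").write_text(frontmatter + "\n" + body, encoding="utf-8")

    # Reference files and scripts live next to SKILL.md, at relative paths.
    for relative_path, content in resources.items():
        target = skill_dir / relative_path
        target.parent.mkdir(parents=True, exist_ok=True)
        target.write_text(content, encoding="utf-8")
    return skill_dir


# Hypothetical skill, written to a temporary directory for demonstration.
with tempfile.TemporaryDirectory() as tmp:
    skill = create_skill(
        Path(tmp),
        "release-notes",
        "Use this skill whenever asked to write release notes.",
        "## How to use this skill\nFollow `examples/template.md`.\n",
        {
            "examples/template.md": "## Added\n## Fixed\n",
            "scripts/list_changes.py": "print('collect changes here')\n",
        },
    )
    files = sorted(p.relative_to(skill).as_posix() for p in skill.rglob("*") if p.is_file())
    print(files)
    # ['SKILL.md', 'examples/template.md', 'scripts/list_changes.py']
```

Because the result is plain files, a skill folder can be reviewed and versioned like any other source directory.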